Set up and govern Claude Code
Deploy Claude Code across your organization end to end: setup, governance, and rollout.
Plan your rollout
Deployment wizard
Answer a few questions about your environment and get a tailored Claude Code deployment guide.
Read the enterprise admin guide
The four phases of a Claude Enterprise rollout: technical setup, launch, enablement, and scaling adoption.
Enterprise billing
How usage is metered and invoiced on your Enterprise plan.
Communications toolkit
Ready-to-send Slack, Teams, and email templates for every stage of your rollout.
Reference
- Enterprise deployment overview
- Amazon Bedrock
- Google Vertex AI
- Microsoft Foundry
- Development containers
- Authentication
- Enterprise network configuration
- LLM gateway configuration
- Security model
- Server-managed settings
- Zero data retention
- Data usage
- Legal and compliance
- Team usage analytics
- Monitoring with OpenTelemetry